# Statement Auditor — managed-agent template

## Overview

Audits pre-generated LP (limited partner) statements before they are distributed. It shares its source with the [`statement-auditor`](../../plugins/agent-plugins/statement-auditor) Cowork plugin; this directory is the Managed Agent cookbook for `POST /v1/agents`.

## Deploy

```bash
export ANTHROPIC_API_KEY=sk-ant-...
export NAV_MCP_URL=...
../../scripts/deploy-managed-agent.sh statement-auditor
```
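
The deploy script runs as a child process, so it only sees variables that were exported. Here is a minimal preflight sketch. `require_env` is a hypothetical helper (not part of this repo), and it assumes a value still ending in `...` is an unfilled placeholder.

```bash
# Hypothetical helper: succeed only if every named variable is exported and filled in.
require_env() {
  missing=0
  for name in "$@"; do
    # printenv only reports exported variables, which is what a child script inherits.
    value=$(printenv "$name" || true)
    case "$value" in
      # Assumption: a trailing "..." means the README placeholder was left in place.
      "" | *...)
        echo "missing or placeholder: $name" >&2
        missing=1
        ;;
    esac
  done
  return "$missing"
}

if require_env ANTHROPIC_API_KEY NAV_MCP_URL; then
  echo "environment ready"
else
  echo "environment incomplete"
fi
```

To gate the deploy on the check, run `require_env ANTHROPIC_API_KEY NAV_MCP_URL && ../../scripts/deploy-managed-agent.sh statement-auditor`.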

## Steering events

See [`steering-examples.json`](./steering-examples.json) for example events.

## Security & handoffs

Generated statements are treated as untrusted input, since the upstream system that produces them is out of scope. Isolation is split across three tiers:

| Tier | Touches untrusted docs? | Tools | Connectors |
|---|---|---|---|
| **`statement-reader`** | **Yes** | `Read`, `Grep` only | None |
| `reconciler` / Orchestrator | No | `Read`, `Grep`, `Glob`, `Agent` | nav (read-only) |
| **`flagger`** (Write-holder) | No | `Read`, `Write`, `Edit` | None |

`flagger` produces `./out/signoff-<batch>.xlsx`.
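
The tier table implies an invariant: the tier that reads untrusted statements can neither write files nor delegate to other agents. The sketch below encodes the table as an allowlist and checks that property. The function names and the lowercase `orchestrator` key are hypothetical, and this models the policy rather than showing how the platform enforces it.

```bash
# Tool allowlist per tier, copied from the table (hypothetical helper).
tools_for() {
  case "$1" in
    statement-reader)          echo "Read Grep" ;;
    reconciler | orchestrator) echo "Read Grep Glob Agent" ;;
    flagger)                   echo "Read Write Edit" ;;
    *)                         echo "" ;; # unknown tier: no tools
  esac
}

# Only statement-reader touches untrusted documents.
touches_untrusted() { [ "$1" = "statement-reader" ]; }

# allowed TIER TOOL: whole-word match against the tier's allowlist.
allowed() {
  case " $(tools_for "$1") " in
    *" $2 "*) return 0 ;;
    *)        return 1 ;;
  esac
}

# Fail if any tier exposed to untrusted input holds Write, Edit, or Agent.
isolation_holds() {
  for tier in statement-reader reconciler orchestrator flagger; do
    if touches_untrusted "$tier"; then
      for tool in Write Edit Agent; do
        if allowed "$tier" "$tool"; then return 1; fi
      done
    fi
  done
  return 0
}

if isolation_holds; then echo "isolation holds"; fi # prints "isolation holds"
```

Keeping these capabilities apart means text injected into a statement lands in a tier that can only read and search.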

**Not guaranteed:** this agent only recommends pass or hold; investor relations (IR) distributes statements after human sign-off.
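
That handoff can be sketched as a small decision table in which a `pass` alone never releases a statement. `next_step`, its `yes`/`no` argument, and its output strings are hypothetical.

```bash
# Hypothetical helper. Usage: next_step <pass|hold> <signed off: yes|no>
next_step() {
  case "$1:$2" in
    pass:yes | hold:yes) echo "IR distributes" ;;
    pass:no)             echo "awaiting human sign-off" ;;
    hold:no)             echo "held for review" ;;
    *)                   echo "invalid input: $1 $2" >&2; return 1 ;;
  esac
}

next_step pass no  # prints "awaiting human sign-off"
next_step pass yes # prints "IR distributes"
next_step hold no  # prints "held for review"
```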
